# Linear × Claude Managed Agents bridge

Stateless webhook bridge: Linear `AgentSessionEvent` → Managed Agents session (with routing metadata) → `session.status_idled` webhook → `createAgentActivity` reply.
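
A minimal sketch of why the bridge can stay stateless, with the routing metadata stored on the session: the inbound handler writes the Linear identifiers onto the session, and the `session.status_idled` handler reads them back. The metadata keys (`linear_session_id`, `linear_org_id`) are the ones the bridge sets. The types and function names here are hypothetical; take the real shapes from `/claude-api` and the code in `src/`.

```typescript
// Hypothetical shapes, not the real Linear or Managed Agents payloads.
type LinearTarget = { agentSessionId: string; organizationId: string };
type RetrievedSession = { id: string; metadata: Record<string, string> };

// Inbound: turn the Linear identifiers into metadata for the new session.
function routingMetadata(target: LinearTarget): Record<string, string> {
  return {
    linear_session_id: target.agentSessionId,
    linear_org_id: target.organizationId,
  };
}

// Outbound: recover the reply target from the retrieved session.
// Returns null when either key is missing, so the caller can skip the session.
function replyTarget(session: RetrievedSession): LinearTarget | null {
  const agentSessionId = session.metadata["linear_session_id"];
  const organizationId = session.metadata["linear_org_id"];
  if (!agentSessionId || !organizationId) return null;
  return { agentSessionId, organizationId };
}
```

The session itself carries the routing state, so the server needs no lookup table between the two webhooks, and a `null` result marks a session this bridge did not start.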

## When the user asks to set this up, get it working, or debug it

1. **Invoke `/claude-api` first.** That skill loads the full Managed Agents API reference (agents, sessions, environments, events, webhooks, outcomes, multiagent, vaults, memory stores). Use it as the source of truth for any SDK call you write or edit. Don't guess field names.
2. **Read `./skill.md`** and walk the user through it step by step. It has the ordered checklist, every gotcha (workspace-scoped webhooks, `actor=app` OAuth, the 10-second ack rule, retrieve-then-filter, the open install endpoint), and the debugging table.
3. **After the base bridge works, offer extensions.** Ask the user which (if any) they want. For agent-side changes, edit `agents/linear-assistant.md` and run a bare `ant apply --yes`, which publishes the edit as a new agent version. For session-side changes, edit `src/agent.ts`. Some extensions need both. A new resource is one more file (`memory_stores/<name>.yaml`, `vaults/<name>.yaml`, another `agents/<name>.md`): run `ant apply --yes agents environments memory_stores vaults` (naming only the directories that exist) to create it and record it in `claude-lock.json`, then read its ID in `src/resources.ts` the same way the agent's ID is read.
   - **GitHub repo**: mount a repo into the session container (`resources: [{type: "github_repository", ...}]` on `sessions.create`)
   - **MCP tools**: e.g. Linear or GitHub MCP so the agent can act, not only reply (`mcp_servers` + `mcp_toolset` in `agents/linear-assistant.md`, a `vaults/<name>.yaml` for the credential, which `ant apply` manages from ant 1.34, then `vault_ids` on the session)
   - **Outcomes**: rubric-graded iterate loop (`user.define_outcome` event instead of `user.message`)
   - **Multiagent**: coordinator + subagent roster (`multiagent: {type: coordinator, agents: [./<other>.md]}` in `agents/linear-assistant.md`; `ant apply` resolves the path and pins the version)
   - **Memory store**: cross-session persistence (add `memory_stores/<name>.yaml`, apply it, then `resources: [{type: "memory_store", ...}]` on `sessions.create` with the store's ID from `claude-lock.json`)
   - **Custom tools**: host-side execution via `agent.custom_tool_use` / `user.custom_tool_result`

   Pull exact shapes from the `/claude-api` skill's `shared/managed-agents-*.md` docs.
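
The session-side extensions above can be sketched as one helper that collects the extra `sessions.create` fields and picks the first event type. Only `resources`, `vault_ids`, the two resource `type` values, and the two event names come from this file; `Extensions`, `sessionExtras`, and `firstEventType` are hypothetical, and the remaining resource fields are passed through unchanged because their real names must come from `/claude-api`.

```typescript
// Hypothetical input: each resource entry holds the fields documented in /claude-api.
type Extensions = {
  githubRepo?: Record<string, unknown>;
  memoryStore?: Record<string, unknown>;
  vaultIds?: string[];
  useOutcome?: boolean;
};

type SessionExtras = {
  resources?: Array<Record<string, unknown>>;
  vault_ids?: string[];
};

// Hypothetical helper: build only the fields the chosen extensions need.
function sessionExtras(ext: Extensions): SessionExtras {
  const resources: Array<Record<string, unknown>> = [];
  // `type` is written after the spread so caller fields cannot override it.
  if (ext.githubRepo) resources.push({ ...ext.githubRepo, type: "github_repository" });
  if (ext.memoryStore) resources.push({ ...ext.memoryStore, type: "memory_store" });

  const extras: SessionExtras = {};
  if (resources.length > 0) extras.resources = resources;
  if (ext.vaultIds && ext.vaultIds.length > 0) extras.vault_ids = ext.vaultIds;
  return extras;
}

// Hypothetical helper: outcomes replace the plain message event.
function firstEventType(ext: Extensions): string {
  return ext.useOutcome ? "user.define_outcome" : "user.message";
}
```

With no extensions selected, `sessionExtras({})` returns an empty object, so spreading it into the existing `sessions.create` arguments leaves the base bridge unchanged.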

Run the server with `bun run dev`.

Provision the agent by running `ant apply --yes agents environments` from this directory (ant 2.0 or later). Name the directories rather than `.`, and pass `--yes` because you have no terminal for the confirmation prompt; use `--dry-run` to show the plan first. The command creates the agent and environment from `agents/linear-assistant.md` and `environments/linear-assistant.yaml` and records their IDs in `claude-lock.json`, which `src/resources.ts` reads. Re-runs push file edits onto the same resources.

`ant apply` needs `ant auth login` or an exported `ANTHROPIC_API_KEY`; it does not read `.env`. If it prints `refusing to apply`, a resource was changed or archived in the Console: show the user the reason before reaching for `--force`.
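
A minimal sketch of these provisioning rules as code, using only the flags, directory names, and message quoted in this file. `applyArgs` and `needsUserReview` are hypothetical helpers, and matching the refusal by substring is an assumption about the CLI's output.

```typescript
// Resource directories named in this file, in the order passed to `ant apply`.
const RESOURCE_DIRS = ["agents", "environments", "memory_stores", "vaults"];

// Hypothetical helper: build the arguments for `ant` from the entries present
// in this directory. It names directories explicitly and never adds --force.
function applyArgs(present: string[], dryRun = false): string[] {
  const dirs = RESOURCE_DIRS.filter((dir) => present.includes(dir));
  if (dirs.length === 0) throw new Error("no resource directories found");
  return ["apply", dryRun ? "--dry-run" : "--yes", ...dirs];
}

// Hypothetical helper: true when the output should be shown to the user
// instead of retried. Assumes the message appears verbatim in the output.
function needsUserReview(output: string): boolean {
  return output.includes("refusing to apply");
}

// Unrelated entries such as "src" are ignored.
const args = applyArgs(["src", "environments", "agents"]);
// → ["apply", "--yes", "agents", "environments"]
```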
