# Linear × Claude Managed Agents

`@mention` a Claude [Managed Agent](https://platform.claude.com/docs/en/managed-agents/overview) in a Linear issue, or assign the issue to it, and get the reply as a comment. The bridge is stateless: the session's `metadata` (`linear_session_id`, `linear_org_id`) is the only routing state, so there is no database and no mapping table.

```
Linear @mention ──▶ /linear-webhook ──▶ sessions.create (+ metadata) ──▶ 200
                                                   │
                                 Claude runs to idle on Anthropic infra
                                                   │
/managed-agents/webhook ◀── session.status_idled ◀─┘
      │
      └──▶ sessions.retrieve → read metadata → createAgentActivity
```
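
A minimal sketch of that metadata round trip, with the SDK and Linear calls left out. The two metadata keys and the `session.status_idled` event name come from this README; `Route`, `toMetadata`, `toRoute`, and the example IDs are hypothetical and may not match what `src/` uses.

```typescript
// Hypothetical type: where a reply should be delivered in Linear.
interface Route {
  linearSessionId: string;
  linearOrgId: string;
}

// Outbound half (hypothetical helper): the metadata to attach on sessions.create.
function toMetadata(route: Route): Record<string, string> {
  return {
    linear_session_id: route.linearSessionId,
    linear_org_id: route.linearOrgId,
  };
}

// Inbound half (hypothetical helper): rebuild the route from the retrieved
// session's metadata. Returns null when there is nothing to post.
function toRoute(
  eventType: string,
  metadata: Record<string, string | undefined>,
): Route | null {
  if (eventType !== "session.status_idled") return null;
  const { linear_session_id, linear_org_id } = metadata;
  // A session missing either key cannot be routed, so skip it.
  if (!linear_session_id || !linear_org_id) return null;
  return { linearSessionId: linear_session_id, linearOrgId: linear_org_id };
}

// Placeholder IDs, for illustration only.
const sent = toMetadata({ linearSessionId: "example-session", linearOrgId: "example-org" });
console.log(toRoute("session.status_idled", sent));
console.log(toRoute("session.status_idled", {})); // null
```

Because the route travels with the session, the webhook handler needs no in-memory record of the request that created it.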

## Quickstart

Needs [Bun](https://bun.sh/), the [`ant` CLI](https://platform.claude.com/docs/en/cli-sdks-libraries/cli/quickstart) 2.0 or later (`brew install anthropics/tap/ant`), a public HTTPS tunnel such as ngrok, admin rights on a Linear workspace, and Anthropic auth: `ant auth login` once, or an API key from [platform.claude.com](https://platform.claude.com/).

```bash
cd managed-agents/linear
bun install
claude "walk me through setting this up"   # reads skill.md and drives the rest
```

Claude walks you through the Linear OAuth app, the agent and webhook, the env vars, and `bun run dev`, in an order where each step has what it needs from the ones before it.

Or by hand:

```bash
ant auth login                  # or export ANTHROPIC_API_KEY
ant apply agents environments   # creates the agent + environment, records their IDs in claude-lock.json
cp .env.example .env            # then follow the local dev checklist in skill.md for the Linear and webhook halves
bun run dev
```

[`ant apply`](https://platform.claude.com/docs/en/cli-sdks-libraries/cli/apply) reads the agent from [`agents/linear-assistant.md`](agents/linear-assistant.md), whose frontmatter is the configuration and whose prose is the system prompt, and the environment from [`environments/linear-assistant.yaml`](environments/linear-assistant.yaml). It shows the plan, creates both once you approve, and writes their IDs to `claude-lock.json`, which is where the bridge reads them.

To change the agent (model, prompt, tools), edit its file and run `ant apply` with no arguments. That reconciles every file the lockfile tracks and publishes a new version of the same agent.

This repository keeps `claude-lock.json` out of version control, since every reader creates their own resources. In a project of your own, commit it.
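
The lookup order in `src/resources.ts` (lockfile first, then a `CLAUDE_*_ID` variable) can be sketched roughly as follows. This README does not spell out the lockfile's schema, so the sketch assumes the IDs are already parsed into a map keyed by file path; `resolveId`, `CLAUDE_EXAMPLE_ID`, and the example IDs are hypothetical.

```typescript
// Hypothetical helper: prefer the lockfile entry, fall back to an env var.
// Assumption: lockedIds maps a resource file path to the ID parsed from claude-lock.json.
function resolveId(
  file: string,
  envVar: string,
  lockedIds: Map<string, string>,
  env: Record<string, string | undefined>,
): string {
  const id = lockedIds.get(file) ?? env[envVar];
  if (!id) {
    // Neither source has an ID: fail with a message that names both fixes.
    throw new Error(`No ID for ${file}: run "ant apply agents environments" or set ${envVar}`);
  }
  return id;
}

// Placeholder values; CLAUDE_EXAMPLE_ID is a hypothetical variable name.
const agentFile = "agents/linear-assistant.md";
const exampleEnv = { CLAUDE_EXAMPLE_ID: "id-from-env" };
const locked = new Map([[agentFile, "id-from-lockfile"]]);

console.log(resolveId(agentFile, "CLAUDE_EXAMPLE_ID", locked, exampleEnv)); // id-from-lockfile
console.log(resolveId(agentFile, "CLAUDE_EXAMPLE_ID", new Map(), exampleEnv)); // id-from-env
```

With this order, an env var only takes effect for a resource the lockfile has no entry for.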

## Before you expose it

`/oauth/authorize` has no login in front of it, and every mention from an installed workspace runs a session on your Anthropic credentials. To limit that exposure, the first Linear workspace to install owns the bridge, and installs from any other workspace are refused and revoked. To pin which workspace that is, or to serve more than one, set `LINEAR_ALLOWED_ORG_IDS` in `.env` (the server logs the organization ID on install). See "Issue text is untrusted input" in `skill.md` for what a mention can make the agent do.
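
A minimal sketch of that install check, assuming `LINEAR_ALLOWED_ORG_IDS` is comma-separated and that a non-empty allowlist replaces the first-install rule. `parseAllowlist`, `mayInstall`, and the organization IDs are hypothetical; storing the owner and revoking refused installs are left to the caller.

```typescript
// Assumption: LINEAR_ALLOWED_ORG_IDS is a comma-separated list.
function parseAllowlist(raw: string | undefined): Set<string> {
  const ids = (raw ?? "")
    .split(",")
    .map((id) => id.trim())
    .filter((id) => id.length > 0);
  return new Set(ids);
}

// Hypothetical helper: decide whether an organization may complete the install.
// ownerOrgId is null until some workspace has installed.
function mayInstall(
  orgId: string,
  allowlist: Set<string>,
  ownerOrgId: string | null,
): boolean {
  // Assumption: an explicit allowlist takes precedence over first-install ownership.
  if (allowlist.size > 0) return allowlist.has(orgId);
  // No allowlist: accept the first install, and reinstalls by that same owner.
  return ownerOrgId === null || ownerOrgId === orgId;
}

// Placeholder organization IDs.
const unset = parseAllowlist(undefined);
console.log(mayInstall("org-a", unset, null)); // true
console.log(mayInstall("org-b", unset, "org-a")); // false
console.log(mayInstall("org-b", parseAllowlist("org-a, org-b"), "org-a")); // true
```

The first call shows the gap the allowlist closes: with no allowlist and no owner yet, any workspace that reaches the URL is accepted.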

## Files

| File | Role |
|---|---|
| `agents/linear-assistant.md`, `environments/linear-assistant.yaml` | The agent and its environment, as files for `ant apply` |
| `src/resources.ts` | Reads the agent and environment IDs from `claude-lock.json`, falling back to the `CLAUDE_*_ID` env vars for any ID the lockfile lacks |
| `src/main.ts` | Bun server, routes |
| `src/oauth.ts` | Linear OAuth (`actor=app`, single-use `state`) + token store |
| `src/agent.ts` | `sessions.create` with routing metadata + `user.message` |
| `src/managed-agents-webhook.ts` | `beta.webhooks.unwrap` → filter by metadata → post reply |
| `skill.md` | Mental model, gotchas, setup checklist, debugging |
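
One way to get the single-use `state` listed for `src/oauth.ts` is to delete each value the first time it is checked. This is a sketch, not the file's contents: the in-memory map, the ten-minute expiry, and the names `issueState` and `consumeState` are all assumptions.

```typescript
import { randomUUID } from "node:crypto";

// Assumption: ten minutes is long enough to finish the OAuth redirect.
const STATE_TTL_MS = 10 * 60 * 1000;

// Assumption: in-memory store mapping each pending state to its expiry time.
const pendingStates = new Map<string, number>();

// Hypothetical helper: mint an unguessable state for the authorize redirect.
function issueState(now: number = Date.now()): string {
  const state = randomUUID();
  pendingStates.set(state, now + STATE_TTL_MS);
  return state;
}

// Hypothetical helper: validate the state returned on the OAuth callback.
function consumeState(state: string, now: number = Date.now()): boolean {
  const expiresAt = pendingStates.get(state);
  // Delete before deciding, so a replayed callback finds nothing.
  pendingStates.delete(state);
  return expiresAt !== undefined && now < expiresAt;
}

const issued = issueState();
console.log(consumeState(issued)); // true
console.log(consumeState(issued)); // false
```

In this sketch a restart drops pending states, and states that are never redeemed stay in the map, so a long-running server would also need to sweep expired entries.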

Requires `@anthropic-ai/sdk` ≥ 1.0.0.
