# Setup tips & tricks: Linear × Claude Managed Agents webhook bridge

Things that aren't obvious from the docs and tend to cost debugging time.

---

## Mental model

### A webhook is "call me when something happens"

It's an HTTP POST a service sends to a URL you gave it, with a small JSON body describing an event. You register the URL once, and the service calls it whenever the event fires. No polling, no held-open connections.

### The bridge is mandatory (today)

Linear's Agent Platform and Managed Agents don't share a wire format or credentials. Something has to translate "Linear @mention" → "`user.message`" on the way in, and "session idle" → "Linear comment" on the way out, while holding both sets of keys. That's the bridge.

### Two webhooks, one bridge

- **Linear → bridge** (`/linear-webhook`) fires on @mention or assignment. Payload carries `agentSession.id`, `organizationId`, and issue context.
- **Anthropic → bridge** (`/managed-agents/webhook`) fires when a session idles or terminates. Payload identifies the session by ID and carries **nothing else** about it.

Neither carries a "callback URL." Neither carries the agent's output. Both are *signals* with IDs.

### The webhook is a doorbell, not a delivery

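Anthropic's `session.status_idled` payload is deliberately thin: `{type, id}`, where `id` is the session ID (not the top-level `event.id` you dedupe on). You always follow up with `sessions.retrieve(id)` (to get metadata) and `sessions.events.list(id)` (to get the output). Push the signal, pull the data. Retries stay cheap, and you read the session's current state instead of a snapshot taken when the event fired.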
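
A minimal sketch of "push the signal, pull the data". `SessionsApi` and `pullResult` are hypothetical stand-ins, not the SDK's types.

```typescript
// Hypothetical, simplified shapes: the real SDK types are richer.
interface SessionsApi {
  retrieve(id: string): Promise<{ id: string; metadata: Record<string, string> }>;
  events: { list(id: string): Promise<unknown> };
}

// The webhook supplies only { type, id }. Everything else is fetched.
async function pullResult(sessions: SessionsApi, signal: { type: string; id: string }) {
  const session = await sessions.retrieve(signal.id); // where to reply
  const events = await sessions.events.list(signal.id); // what to say
  return { metadata: session.metadata, events };
}
```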

### `metadata` is the entire routing state

When the bridge creates the session, it sets `metadata: {linear_session_id, linear_org_id}`. When the idle webhook arrives later with only a session ID, the bridge retrieves the session, reads those keys back, and knows exactly where to reply without looking anything up locally. This is what makes reply routing stateless: it survives a bridge restart.
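
A minimal sketch of that round trip. The two metadata keys come from the bridge. `Route`, `toMetadata`, and `fromMetadata` are hypothetical names.

```typescript
// Hypothetical type: where a reply has to go.
interface Route {
  linearSessionId: string;
  linearOrgId: string;
}

// On the way in: attach the route to the session being created.
function toMetadata(route: Route): Record<string, string> {
  return {
    linear_session_id: route.linearSessionId,
    linear_org_id: route.linearOrgId,
  };
}

// On the way out: rebuild the route, or return null if either key is missing.
function fromMetadata(metadata: Record<string, string> | null | undefined): Route | null {
  const linearSessionId = metadata?.linear_session_id;
  const linearOrgId = metadata?.linear_org_id;
  return linearSessionId && linearOrgId ? { linearSessionId, linearOrgId } : null;
}
```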

---

## Gotchas

### Anthropic webhooks are workspace-scoped

The endpoint you register in Console only receives events for sessions **in that same workspace**. If your Anthropic credentials belong to workspace A but you registered the endpoint in workspace B, you get **zero deliveries, silently**. Match the workspace picker on the Console's Webhooks page to the Workspace column on your API key, or to the workspace `ant auth login` signed you into.

### A workspace webhook fires for *every* session in the workspace

Not only yours. If the Anthropic workspace is shared with other agents, scripts, or teammates, every `session.status_idled` in that workspace hits your endpoint. Your handler **must** filter: `sessions.retrieve(id)` → check for your `metadata` keys → return 204 for anything that isn't yours. Treat a 404 or 403 from `sessions.retrieve` as "not yours" too, because sessions created under other API keys in the same workspace aren't readable by yours. Catch only those two: a 429 or 5xx is a real failure that should be retried.

Corollaries: subscribe only to the event types you need (`session.status_idled`, `session.status_terminated`), not "All events". For production, consider a dedicated Anthropic workspace so there are no unrelated sessions to discard.
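
The filter can be sketched like this, assuming the error thrown by the retrieve call exposes the HTTP code as a numeric `status`. `loadIfOurs` and the injected `retrieve` function are hypothetical.

```typescript
// Hypothetical minimal shape of a retrieved session.
interface Session {
  metadata?: Record<string, string> | null;
}

// Resolves to the session if it carries our routing keys, or null if the
// webhook should answer 204. Rethrows anything a retry could fix.
async function loadIfOurs(
  retrieve: (id: string) => Promise<Session>,
  id: string,
): Promise<Session | null> {
  let session: Session;
  try {
    session = await retrieve(id);
  } catch (err) {
    // Assumption: API errors carry a numeric `status`.
    const status = (err as { status?: number }).status;
    if (status === 404 || status === 403) return null; // another key's session
    throw err; // 429, 5xx, network errors
  }
  const meta: Record<string, string> = session.metadata ?? {};
  return meta.linear_session_id && meta.linear_org_id ? session : null;
}
```

The caller maps `null` to a 204 and a thrown error to a non-2xx response, so the delivery is retried.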

### Linear OAuth apps are workspace-admin-only

OAuth apps live at `linear.app/<your-workspace>/settings/api`. In the sidebar it's **Administration → API**, then the **OAuth Applications** section. If you're not an admin of your company workspace, spin up a free personal workspace for testing. It takes two minutes and you won't install an experimental agent into production.

When creating the app, the **Developer URL** field is required but cosmetic (it's a link shown on the consent screen). Any real `https://` URL is fine.

### `actor=app` is the load-bearing OAuth parameter

`scope=app:assignable,app:mentionable` + `actor=app` is what creates an **app user** in the Linear workspace that shows up in the @-picker. A personal `LINEAR_API_KEY` won't do this. The bridge must post back *as the app*, via the OAuth token.
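
A minimal sketch of the authorize redirect with both parameters in place. The endpoint `https://linear.app/oauth/authorize` and the `authorizeUrl` helper are assumptions, and your app may need more scopes than the two shown here.

```typescript
// Hypothetical helper: the URL that /oauth/authorize redirects the browser to.
function authorizeUrl(clientId: string, redirectUri: string, state: string): string {
  const url = new URL("https://linear.app/oauth/authorize"); // assumed endpoint
  url.searchParams.set("client_id", clientId);
  url.searchParams.set("redirect_uri", redirectUri);
  url.searchParams.set("response_type", "code");
  url.searchParams.set("scope", "app:assignable,app:mentionable");
  url.searchParams.set("actor", "app"); // installs an app user instead of acting as you
  url.searchParams.set("state", state);
  return url.toString();
}
```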

### `BASE_URL` has to match the callback URL exactly

`src/oauth.ts` builds the redirect URI as `${BASE_URL}/oauth/callback` and sends it on both the authorize redirect and the token exchange. Linear rejects the exchange unless it matches the callback URL registered on the OAuth app character for character. A new ngrok URL means updating `.env`, the callback and webhook URLs on the Linear app, and the webhook endpoint in Console.
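
One easy mismatch is a trailing slash on `BASE_URL`, which yields `//oauth/callback`. A sketch of one way to avoid it, assuming a standard OAuth 2.0 form body for the exchange. Both helpers are hypothetical, and the slash trimming is not a claim about what `src/oauth.ts` does.

```typescript
// Hypothetical single source of truth for the redirect URI.
function redirectUri(baseUrl: string): string {
  return `${baseUrl.replace(/\/+$/, "")}/oauth/callback`; // drop trailing slashes
}

// Assumption: standard authorization-code fields (RFC 6749), form-encoded.
function tokenExchangeBody(
  baseUrl: string,
  code: string,
  clientId: string,
  clientSecret: string,
): URLSearchParams {
  return new URLSearchParams({
    grant_type: "authorization_code",
    code,
    redirect_uri: redirectUri(baseUrl), // same string the authorize step sent
    client_id: clientId,
    client_secret: clientSecret,
  });
}
```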

### The first install owns the bridge

`/oauth/authorize` has no login in front of it. Anyone who can reach the server could install the agent into a Linear workspace they administer, and from then on every mention there would run a session on your Anthropic credentials. So the gate fails closed. With `LINEAR_ALLOWED_ORG_IDS` unset, the first workspace to install is the only one the bridge serves: a later install from a different workspace gets a 403 and its token is revoked, and webhook events from it are ignored. Install your own workspace right after you start the server, and check the log line names it.

Set `LINEAR_ALLOWED_ORG_IDS` to a comma-separated list of organization IDs to pin that choice or to serve more than one workspace. The server logs the organization ID on each install. To hand the bridge to a different workspace, delete `.linear-tokens.json` and install again.
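
A minimal sketch of the gate, where `installed` is a list of the installed organization IDs in install order. The function names are hypothetical.

```typescript
// Turns "a, b,," into ["a", "b"]. Unset or empty means "not pinned".
function parseAllowlist(raw: string | undefined): string[] {
  return (raw ?? "").split(",").map((id) => id.trim()).filter((id) => id !== "");
}

// Hypothetical check for the OAuth callback. False means 403 and revoke the token.
function mayInstall(orgId: string, allowlist: string | undefined, installed: string[]): boolean {
  const pinned = parseAllowlist(allowlist);
  if (pinned.length > 0) return pinned.includes(orgId);
  // installed[0] is the first workspace that installed.
  return installed.length === 0 || installed[0] === orgId;
}

// Hypothetical check for webhook events. With no install yet, nobody is served.
function mayServe(orgId: string, allowlist: string | undefined, installed: string[]): boolean {
  const pinned = parseAllowlist(allowlist);
  return pinned.length > 0 ? pinned.includes(orgId) : installed[0] === orgId;
}
```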

The flow also uses a single-use `state` value that expires after 10 minutes, so a callback only succeeds if this server started it. Restarting the server forgets pending states. If you see "Unknown or expired state", start again at `/oauth/authorize`.
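
A minimal sketch of a single-use, expiring `state`, assuming an in-memory map and 32 random bytes per value. `issueState` and `consumeState` are hypothetical names.

```typescript
import { randomBytes } from "node:crypto";

const STATE_TTL_MS = 10 * 60 * 1000;
const pendingStates = new Map<string, number>(); // state -> expiry time in ms

// Hypothetical: called by /oauth/authorize.
function issueState(now: number = Date.now()): string {
  // The route is public, so drop expired entries each time a new one is issued.
  pendingStates.forEach((expiresAt, key) => {
    if (expiresAt <= now) pendingStates.delete(key);
  });
  const state = randomBytes(32).toString("hex"); // assumption: 32 bytes
  pendingStates.set(state, now + STATE_TTL_MS);
  return state;
}

// Hypothetical: called by /oauth/callback. False means "Unknown or expired state".
function consumeState(state: string, now: number = Date.now()): boolean {
  const expiresAt = pendingStates.get(state);
  pendingStates.delete(state); // single use, whether or not it was still valid
  return expiresAt !== undefined && now < expiresAt;
}
```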

### The idle webhook only trusts routes it signed

`metadata` says where to reply, but it does not prove the session is the bridge's. Anyone with credentials for the same Anthropic workspace can start a session, on this same agent, with `linear_session_id` and `linear_org_id` of their choosing. A handler that trusted those keys would post their text into your Linear issue with your token. Checking `session.agent.id` and `session.environment_id` is a useful first filter and nothing more, because agent IDs are not secrets.

So at kickoff `src/agent.ts` stores `linear_route_sig`, an HMAC over the Claude session ID, the Linear session ID, and the organization ID. The key is derived from `LINEAR_CLIENT_SECRET`, which never leaves the bridge. `src/managed-agents-webhook.ts` recomputes the HMAC and compares it in constant time before posting anything. Four details matter:

- **It is bound to one session.** The Claude session ID is part of the signed text on purpose: metadata is readable by the same people who can forge it, so a signature over the route alone could be copied onto another session.
- **It is single-use.** Anyone with workspace credentials can still send another message to a signed session, and its next idle would post their text into the issue. So once the bridge has delivered, or decided it never will, it deletes `linear_route_sig` from the metadata, and later idles are refused. A retryable failure leaves it in place so the retry can still verify.
- **It has a local backstop.** The bridge also remembers delivered sessions in memory and takes a per-session lock right after verifying, because the remote delete can fail and two idle events for one session carry different event ids.
- **It expires.** The signed text includes an issued-at time, and a route older than 24 hours is refused, so one whose delivery keeps failing does not stay live forever. An agent run longer than that loses its reply. Raise `MAX_AGE_SECONDS` in `src/route-signature.ts` if your runs take longer.

If you fork this, keep the verify call between the metadata read and the first Linear call, and keep the delete after the delivery. Rotating `LINEAR_CLIENT_SECRET` invalidates the signatures of sessions still running, and their replies are dropped with a log line.
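
A minimal sketch of the sign and verify steps, not a copy of `src/route-signature.ts`. SHA-256, the key-derivation label, the JSON encoding of the signed text, the `<issuedAt>.<hex>` format, and the function names are this sketch's own choices. The delete after delivery and the per-session lock are left out.

```typescript
import { createHmac, timingSafeEqual } from "node:crypto";

const MAX_AGE_SECONDS = 24 * 60 * 60;

// Hypothetical type: everything the signature vouches for.
interface SignedRoute {
  claudeSessionId: string;
  linearSessionId: string;
  linearOrgId: string;
}

function mac(clientSecret: string, route: SignedRoute, issuedAt: number): Buffer {
  // Derive a dedicated key with a fixed label.
  const key = createHmac("sha256", clientSecret).update("route-signature").digest();
  // JSON keeps field boundaries unambiguous ("ab","c" differs from "a","bc").
  const text = JSON.stringify([
    route.claudeSessionId,
    route.linearSessionId,
    route.linearOrgId,
    issuedAt,
  ]);
  return createHmac("sha256", key).update(text).digest();
}

// This sketch's format: "<issuedAt seconds>.<hex digest>".
function signRoute(clientSecret: string, route: SignedRoute, nowSeconds: number): string {
  return `${nowSeconds}.${mac(clientSecret, route, nowSeconds).toString("hex")}`;
}

function verifyRoute(
  clientSecret: string,
  route: SignedRoute,
  signature: string | undefined,
  nowSeconds: number,
): boolean {
  // A deleted or malformed signature is refused. The pattern also fixes the
  // digest at 32 bytes, because timingSafeEqual needs equal lengths.
  const match = /^(\d+)\.([0-9a-f]{64})$/.exec(signature ?? "");
  if (!match) return false;
  const issuedAt = Number(match[1]);
  if (nowSeconds - issuedAt > MAX_AGE_SECONDS) return false;
  return timingSafeEqual(Buffer.from(match[2], "hex"), mac(clientSecret, route, issuedAt));
}
```

In this sketch the issued-at time travels in the clear, but editing it changes the signed text, so a forger can't extend the window.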

### Issue text is untrusted input

The prompt is the issue title, description, and comments, which anyone with access to the Linear workspace can write. `src/agent.ts` wraps each piece in a tag such as `<linear_issue_description>` and the system prompt tells the agent to treat tagged text as data. That lowers the odds that an injected instruction is followed. It does not remove them. The agent has the full toolset (`bash`, web fetch) with `always_allow`, in a sandbox with unrestricted egress, and nobody approves a step. Treat it like running a script a stranger wrote: keep secrets out of the sandbox, and if you mount a repo or add MCP tools, scope their credentials to what a hostile issue should be able to touch. `environments/linear-assistant.yaml` is where to switch networking to `limited` with an allowlist.
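
A minimal sketch of the wrapping. `linear_issue_description` is a tag name from the bridge. Both helpers and the escaping step are this sketch's own. Escaping stops an issue from closing the tag early, and it is still a mitigation rather than a boundary.

```typescript
// Hypothetical helper: escape markup so the text can't end the tag.
function wrapUntrusted(tag: string, text: string): string {
  const escaped = text.replace(/&/g, "&amp;").replace(/</g, "&lt;").replace(/>/g, "&gt;");
  return `<${tag}>\n${escaped}\n</${tag}>`;
}

// Hypothetical prompt builder: the issue description goes through the wrapper.
function buildPrompt(issue: { description: string }): string {
  return wrapUntrusted("linear_issue_description", issue.description);
}
```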

### Linear's 10-second ack rule

The bridge must post *some* `agentActivity` (a `{type: "thought"}` is enough) within 10 seconds of receiving the `AgentSessionEvent`, or Linear marks the session failed. Do this *before* creating the Managed Agents session.
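
A minimal sketch of that ordering. `KickoffDeps`, its two methods, and the `body` field are hypothetical wrappers around the Linear and Anthropic calls.

```typescript
// Hypothetical wrappers, not real SDK signatures.
interface KickoffDeps {
  postActivity(linearSessionId: string, content: { type: string; body: string }): Promise<void>;
  createSession(metadata: Record<string, string>): Promise<{ id: string }>;
}

async function kickoff(
  deps: KickoffDeps,
  event: { agentSession: { id: string }; organizationId: string },
): Promise<string> {
  // Ack first, so a slow session create can't use up Linear's 10 seconds.
  await deps.postActivity(event.agentSession.id, { type: "thought", body: "Thinking…" });
  const session = await deps.createSession({
    linear_session_id: event.agentSession.id,
    linear_org_id: event.organizationId,
  });
  return session.id;
}
```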

### `event.id` is your idempotency key

Anthropic retries failed deliveries with the **same** top-level `event.id`. Dedupe on it, but mark an id as handled only after handling has finished. If the handler threw, the retry has to be processed or the reply is lost. A duplicate that arrives while the first attempt is still running gets a 503, not a 204: acking it would mark the event delivered while the outcome is still unknown.

Return 2xx once you've either handled the event or decided to ignore it. Anything else triggers a retry, and ~20 consecutive failures auto-disable your endpoint. That is why a Linear error that a retry can't fix (no token for the org, a revoked install or a refused token refresh, an agent session Linear has closed) is logged and acked instead of thrown.
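
These rules can be sketched as one wrapper that returns the HTTP status to send. It assumes a single process. `seenEventIds` is the bridge's name, while `inFlight`, `handleOnce`, and `PermanentLinearError` are hypothetical.

```typescript
// Hypothetical marker for Linear errors that a retry can't fix.
class PermanentLinearError extends Error {}

const seenEventIds = new Set<string>(); // finished: handled or deliberately dropped
const inFlight = new Set<string>(); // started, outcome still unknown

async function handleOnce(eventId: string, handle: () => Promise<void>): Promise<number> {
  if (seenEventIds.has(eventId)) return 204; // duplicate of a finished event
  if (inFlight.has(eventId)) return 503; // ask for a retry instead of acking early
  inFlight.add(eventId);
  try {
    await handle();
  } catch (err) {
    console.error(`event ${eventId} failed:`, err);
    // Retryable: leave the id unmarked so the retry is processed.
    if (!(err instanceof PermanentLinearError)) return 500;
  } finally {
    inFlight.delete(eventId);
  }
  seenEventIds.add(eventId);
  return 204;
}
```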

### Stop interrupts the run, best effort

Linear sends Stop as a `prompted` event whose activity carries `signal: "stop"`. Treated as a prompt, it would start a second session. `src/agent.ts` remembers which Claude session is working on each Linear session, sends that session `user.interrupt`, posts "Stopped.", and the idle webhook then skips the interrupted run's half-finished text.

That map is the one piece of state the bridge keeps, and it lives in memory. After a restart the bridge has no record of runs started before it, so Stop says exactly that instead of claiming a stop that did not happen. Reply routing never depends on the map. It still reads `metadata`. For production, keep `linear_session_id → session.id` in Redis or a DB.
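
A minimal sketch of the Stop branch. `StopDeps`, `activeRuns`, `interrupted`, `handlePrompted`, and the wording of the "no record" message are hypothetical.

```typescript
// Hypothetical wrappers: interrupt sends user.interrupt, reply posts to Linear.
interface StopDeps {
  interrupt(claudeSessionId: string): Promise<void>;
  reply(linearSessionId: string, text: string): Promise<void>;
}

const activeRuns = new Map<string, string>(); // Linear session ID -> Claude session ID
const interrupted = new Set<string>(); // the idle webhook skips these sessions

async function handlePrompted(
  deps: StopDeps,
  linearSessionId: string,
  signal: string | undefined,
): Promise<"prompt" | "stopped" | "unknown"> {
  if (signal !== "stop") return "prompt"; // caller handles it as a normal prompt
  const claudeSessionId = activeRuns.get(linearSessionId);
  if (claudeSessionId === undefined) {
    await deps.reply(linearSessionId, "No record of this run, so nothing was stopped.");
    return "unknown";
  }
  // Mark first: the idle webhook can arrive as soon as the interrupt lands.
  interrupted.add(claudeSessionId);
  try {
    await deps.interrupt(claudeSessionId);
  } catch (err) {
    interrupted.delete(claudeSessionId); // the run may continue, so keep its reply
    throw err;
  }
  activeRuns.delete(linearSessionId);
  await deps.reply(linearSessionId, "Stopped.");
  return "stopped";
}
```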

### No approval surface, so tools are `always_allow`

`agents/linear-assistant.md` sets `permission_policy: {type: always_allow}` on the toolset. An `always_ask` tool idles the session to wait for a confirmation, the idle webhook fires, and the bridge posts whatever partial text exists. If you add an approval flow (Linear's `elicitation` activity plus `user.tool_confirmation`), switch the risky tools back to `always_ask`.

### Signature header names

The docs say `X-Webhook-Signature`. The wire uses `Webhook-Signature` / `Webhook-Id` / `Webhook-Timestamp` (Standard Webhooks spec). The SDK's `webhooks.unwrap()` handles this, so it only matters if you're verifying by hand.
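
If you do verify by hand, a minimal sketch, assuming Anthropic follows the Standard Webhooks symmetric scheme unchanged: HMAC-SHA256 over `id.timestamp.body`, keyed by the base64 part of the `whsec_…` secret. The 5-minute tolerance and the `verifyWebhook` name are assumptions.

```typescript
import { createHmac, timingSafeEqual } from "node:crypto";

const TOLERANCE_SECONDS = 5 * 60; // assumption: replay window

// Hypothetical helper. rawBody must be the body exactly as received.
function verifyWebhook(
  secret: string,
  headers: Headers,
  rawBody: string,
  nowSeconds: number,
): boolean {
  const id = headers.get("Webhook-Id");
  const timestamp = headers.get("Webhook-Timestamp");
  const signatures = headers.get("Webhook-Signature");
  if (!id || !timestamp || !signatures) return false;
  // Written as a negation so a non-numeric timestamp (NaN) is refused too.
  if (!(Math.abs(nowSeconds - Number(timestamp)) <= TOLERANCE_SECONDS)) return false;

  const key = Buffer.from(secret.replace(/^whsec_/, ""), "base64");
  const expected = createHmac("sha256", key).update(`${id}.${timestamp}.${rawBody}`).digest();

  // The header is a space-separated list of "v1,<base64>" entries.
  return signatures.split(" ").some((entry) => {
    const [version, value] = entry.split(",");
    if (version !== "v1" || !value) return false;
    const candidate = Buffer.from(value, "base64");
    return candidate.length === expected.length && timingSafeEqual(candidate, expected);
  });
}
```

Read the body as text before parsing it. Re-serialized JSON can differ byte for byte and fail the check.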

---

## Local dev checklist

1. `ngrok http 3000` (or `cloudflared tunnel`) → note the public URL and set it as `BASE_URL` in `.env` (`cp .env.example .env` first). Everything below uses it.
2. `ant auth login` (or export `ANTHROPIC_API_KEY`), then `ant apply agents environments`. It creates the agent and environment and writes their IDs to `claude-lock.json`, which the bridge reads at startup. Nothing to paste into `.env` for them.
3. Linear OAuth app (**Administration → API → OAuth Applications → Create new**):
   - Developer URL = any real `https://` URL (cosmetic).
   - Callback = `<url>/oauth/callback`.
   - Webhook = `<url>/linear-webhook`, events = Agent session events.
   - Copy client ID/secret + webhook secret into `.env`.
4. Claude Console → **Manage → Webhooks**: `<url>/managed-agents/webhook`, events = `session.status_idled` + `session.status_terminated` → copy `whsec_…` → `ANTHROPIC_WEBHOOK_SIGNING_KEY`. **Same workspace as your Anthropic credentials.**
5. `bun run dev`.
6. Visit `<url>/oauth/authorize` → approve → "Agent installed." The server logs `[oauth] installed in "<name>" (<org-id>)`. That workspace now owns the bridge. Put the ID in `LINEAR_ALLOWED_ORG_IDS` to pin it.
7. @mention it in an issue.

### Debugging a silent failure

- **"Thinking…" never appears** → Linear webhook isn't reaching you. Check the Linear app's webhook URL and that ngrok is up. If the log shows `ignored event from org …`, a different workspace installed first or that workspace isn't in `LINEAR_ALLOWED_ORG_IDS`.
- **"Thinking…" appears but no reply** → check `curl localhost:4040/api/requests/http` (ngrok's request log).
  - No POST to `/managed-agents/webhook`: workspace mismatch on the Anthropic side, or endpoint not saved.
  - POST arrives with 401: signing key mismatch.
  - Log shows `could not post to linear=…`: the message names the cause, usually a missing `.linear-tokens.json` entry (reinstall at `/oauth/authorize`).
- **`FATAL: … .linear-tokens.json is not valid`** at startup → the token file is corrupt. The bridge refuses to start on it, because reading it as empty would let any workspace install. Fix the JSON, or delete the file and reinstall at `/oauth/authorize`.
- **`FATAL: no agent or environment ID`** → `ant apply agents environments` hasn't run in this directory yet, so there is no `claude-lock.json` beside `package.json`, or it stopped partway and the lockfile lacks one of the two (run it again and read its error). If you ran it from another directory, the lockfile is there instead: run it again from here.
- **`ant apply` fails with 409 on the environment** → environment names are unique per workspace and someone already created `quickstart-linear-assistant-env` there (an earlier run of this quickstart's old `agents/setup.sh`, usually). The environment is created first, so the agent was not created either. `ant apply` can't adopt an existing resource: change `name` in `environments/linear-assistant.yaml` and run `ant apply agents environments` again. To reuse the existing environment instead, delete `environments/linear-assistant.yaml`, set its ID as `CLAUDE_ENVIRONMENT_ID` in `.env`, and run `ant apply agents`.
- **The agent answers with an old prompt or model** → check the `Using agent ... (from ...)` line the bridge prints at startup. `from CLAUDE_AGENT_ID` means there is no `claude-lock.json` entry and an ID from `.env` is in use (an older setup of this bridge wrote IDs there): run `ant apply agents environments` here, or delete the stale lines.
- **`Linear refused to refresh the token for org …`** in the log → Linear answered `invalid_grant`: the workspace uninstalled the app. Reinstall at `/oauth/authorize`. An `invalid_client` in the log instead means `LINEAR_CLIENT_SECRET` is wrong.
- **"Linear rejected the install"** after approving → the server log has Linear's response. The usual cause is `BASE_URL` not matching the app's callback URL.
- **Old prompt or model persists even though `.env` is correct** → Bun loads `.env.local` over `.env`. If you have one left from the cookbook version of this bridge, delete it.

---

## Production notes

- Replace ngrok with a real deploy (Cloudflare Workers, Fly, etc.). Nothing else changes.
- Replace the in-memory `seenEventIds` Set and the pending OAuth `state` map with Redis or a DB for multi-instance deploys.
- Replace the `.linear-tokens.json` file with a real secret store. The bridge writes it owner-only (`0600`) and replaces it atomically, which is enough for a laptop and not for a server.
- Narrow the Anthropic endpoint's event subscription to exactly what you handle.
